---
name: graphing
description: Compose polished charts (timeseries, bar, line, area, pie, scatter, or anything else the data calls for) from tabular data using the chartkit primitives, producing PNG, SVG, or self-contained interactive HTML. Use when the user asks to chart, graph, plot, or visualize data and wants something better than raw matplotlib defaults.
---

# Graphing

You write the plotting code. The kit provides the parts that should stay consistent across every chart: typography, color derivation from the background, the title and caption frame, and offline HTML packaging. Everything about the chart itself is your judgement applied to the data in front of you.

## The primitives

Import `chartkit` by putting this skill's `scripts/` directory on `sys.path`. Use its absolute path, not a relative path, since your working directory is the user's project. The examples below write it as `/path/to/graphing/scripts`; substitute the real path.

Relevant primitives:
- `theme(bg, font)`: Sets matplotlib rcParams and returns the resolved colors. Foreground colors derive from background luminance, so a dark `bg` produces a correct dark chart. Fields: `bg`, `dark`, `text`, `muted`, `grid`, `spine`, `accent`, `secondary`, `series`, `font_css`.
- `palette(n, base)`: Returns `n` colors. With no `base` it cycles the default series, with a hex `base` it builds a ramp from that color, and with a list `base` it cycles the list.
- `finish(ax, title, subtitle, source)`: Draws the typographic frame: left-aligned bold title, muted subtitle, small provenance caption.
- `save(fig, stem, formats, dpi)`: Writes `stem.png`, `stem.svg`, or both, and returns the paths.
- `write_html(out, data, component_js, title, bg, font)`: Writes a self-contained interactive page. Inlines React, ReactDOM, react-is, and Recharts from `third_party/` so the file opens offline. Your component reads `window.__CHART_DATA__` and renders into `#root`.
- `zero_fill_days(pairs)`, `rolling_mean(values, w)`, `log_floor(values)`: Small data helpers for the gotchas listed below. Use them only when they fit.
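
To see why a dark `bg` is enough to get a dark chart, here is a minimal sketch of luminance-driven foreground selection. It assumes the WCAG relative luminance formula and a cutoff of 0.179. Both function names and the two text colors are hypothetical, and `theme` may use a different formula or cutoff.

```python
def relative_luminance(hex_color):
    """WCAG relative luminance of a '#rrggbb' color: 0.0 is black, 1.0 is white."""
    digits = hex_color.lstrip("#")
    channels = [int(digits[i:i + 2], 16) / 255 for i in (0, 2, 4)]
    # Undo the sRGB gamma curve so the channels are proportional to light output.
    r, g, b = [
        v / 12.92 if v <= 0.04045 else ((v + 0.055) / 1.055) ** 2.4
        for v in channels
    ]
    return 0.2126 * r + 0.7152 * g + 0.0722 * b


def foreground_for(bg):
    """Hypothetical helper, not chartkit's code: pick a text color for a background."""
    # Assumed cutoff: near 0.179, black and white text have equal WCAG contrast.
    dark = relative_luminance(bg) < 0.179
    return {"dark": dark, "text": "#f5f5f5" if dark else "#1a1a1a"}


print(foreground_for("#0f1419"))  # {'dark': True, 'text': '#f5f5f5'}
print(foreground_for("#ffffff"))  # {'dark': False, 'text': '#1a1a1a'}
```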

## Steps

1. **Look at the data and decide what it deserves.** Shape, count, and meaning drive the choice: trends over time want lines or day bars, ranked categories want horizontal bars, parts of a whole with few slices can be a pie, and correlation wants a scatter. Nothing limits you to those: stacked areas, dual axes, small multiples, and annotated thresholds are all just code you write.

2. **Infer colors from context.** Check your conversation and memory for design indicators such as a Tailwind config, CSS variables, or brand guidelines. Also consider the semantic meaning of the data (red or amber for errors, green for success). Pass the destination background to `theme(bg=...)`, and pass brand colors to `palette(base=...)` or directly to the plotting calls. Fall back to the defaults only when nothing is inferable. The font defaults to Inter; change it only when the user names a typeface or the destination has a documented brand font.

3. **Write a short script** in your scratchpad that imports chartkit, builds the figure with plain matplotlib, calls `finish`, and calls `save`. For interactive output, build a Recharts component instead and pass it to `write_html`.

4. **Render and look at the result.** Read the PNG back and check it with your own eyes before handing it over: labels legible, nothing overlapping, colors distinguishable, the story of the data actually visible. Fix and re-render until it is right.
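
When the project exposes CSS variables, step 2 might look like this sketch. The stylesheet, the variable names `--background` and `--brand-primary`, and the `chart_colors` helper are all hypothetical. It assumes six-digit hex values, and real projects will name things differently.

```python
import re

# Hypothetical stylesheet contents; in practice, read the project's CSS file.
css = """
:root {
  --background: #0f1419;
  --brand-primary: #4f8cff;
  --radius: 8px;
}
"""

# Matches only custom properties whose value is a six-digit hex color.
HEX_VAR = re.compile(r"--([\w-]+)\s*:\s*(#[0-9a-fA-F]{6})\b")


def chart_colors(css_text):
    """Hypothetical helper: keyword arguments for theme() and palette()."""
    found = dict(HEX_VAR.findall(css_text))
    # Omit a key when nothing was found, so the kit's defaults apply.
    theme_kwargs = {"bg": found["background"]} if "background" in found else {}
    palette_kwargs = {"base": found["brand-primary"]} if "brand-primary" in found else {}
    return theme_kwargs, palette_kwargs


theme_kwargs, palette_kwargs = chart_colors(css)
print(theme_kwargs, palette_kwargs)  # {'bg': '#0f1419'} {'base': '#4f8cff'}
```

The results would then go to `ck.theme(**theme_kwargs)` and `ck.palette(n, **palette_kwargs)`. Empty dicts fall back to the defaults without a separate code path.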

## The shape of a chart script

PNG or SVG via matplotlib:

```python
import sys
sys.path.insert(0, "/path/to/graphing/scripts")
import chartkit as ck
import matplotlib.pyplot as plt

c = ck.theme()                       # or theme(bg="#0f1419") for a dark surface
fig, ax = plt.subplots(figsize=(10, 5))
# ...plain matplotlib against the data, using c.accent, c.secondary, ck.palette(...)
ck.finish(ax, title="What the chart shows", subtitle="scope or time range",
          source="source: where the data came from, date")
print(ck.save(fig, "out/report", formats=("png", "svg")))
```

Interactive HTML via Recharts, written as plain `React.createElement` with no JSX and no build step:

```python
import json
import sys
sys.path.insert(0, "/path/to/graphing/scripts")
import chartkit as ck

# Hypothetical input file: a list of rows whose keys match the dataKey values ("x", "y").
with open("data.json") as f:
    data = json.load(f)

# "GRID" and "ACCENT" are placeholders for theme colors.
component = """
(function () {
  var e = React.createElement
  var R = window.Recharts
  var DATA = window.__CHART_DATA__
  function App() {
    return e(R.ResponsiveContainer, { width: "100%", height: 420 },
      e(R.LineChart, { data: DATA },
        e(R.CartesianGrid, { stroke: "GRID", vertical: false }),
        e(R.XAxis, { dataKey: "x" }), e(R.YAxis, null),
        e(R.Tooltip, null),
        e(R.Line, { dataKey: "y", stroke: "ACCENT", strokeWidth: 2.4,
                    dot: false, isAnimationActive: false })))
  }
  ReactDOM.createRoot(document.getElementById("root")).render(e(App))
})()
"""
ck.write_html("out/report.html", data, component, title="What the chart shows")
```

Replace the `GRID` and `ACCENT` placeholders with real colors from the theme (its `grid` and `accent` fields), and keep `isAnimationActive: false` so the chart is complete the moment the file opens.
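
One way to do the substitution is sketched here. The `fill_colors` helper and the hex value are hypothetical, and it assumes the theme fields are CSS color strings.

```python
import json


def fill_colors(component_js, colors):
    """Hypothetical helper: swap quoted placeholders like "ACCENT" for real colors."""
    for name, value in colors.items():
        token = f'"{name}"'  # match the quotes too, so identifiers are left alone
        if token not in component_js:
            raise KeyError(f"placeholder {token} not found in component")
        # json.dumps emits a correctly quoted JavaScript string literal.
        component_js = component_js.replace(token, json.dumps(value))
    return component_js


snippet = 'e(R.Line, { dataKey: "y", stroke: "ACCENT" })'
filled = fill_colors(snippet, {"ACCENT": "#4f8cff"})  # stand-in for c.accent
print(filled)  # e(R.Line, { dataKey: "y", stroke: "#4f8cff" })
```

With `c = ck.theme()`, the call would be `fill_colors(component, {"GRID": c.grid, "ACCENT": c.accent})`. Plain replacement avoids `str.format` and f-strings, which would require doubling every brace in the JavaScript.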

## Judgement, not flags

These are the defaults of good charts. Deviate when the data argues for it.

- Rotate x labels only when they would otherwise collide. Short labels stay horizontal.
- Cap bar width when there are few categories. Two bars should not fill the canvas edge to edge.
- Label bars with their values when there are roughly a dozen or fewer. Axes and gridlines are for reading trends, not exact values.
- Rank categorical bars by value unless the categories have a natural order.
- Long category names read better on a horizontal bar chart.
- A title states what the chart shows. A subtitle carries the time range or scope. The source caption says where the data came from and when. Skip any of them only deliberately.
- Add a legend only when there is more than one series. A single series is named by the title.
- Annotate the chart with what matters: a deploy line, a threshold, the peak, the anomaly the user asked about. An annotation the reader did not need is clutter.
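
Several of these defaults can be sketched together in plain matplotlib: ranked horizontal bars, capped bar thickness, value labels, and one threshold annotation. The `ranked_barh` helper, its parameters, the data, and the colors are hypothetical, and `bar_label` assumes matplotlib 3.4 or later.

```python
import matplotlib
matplotlib.use("Agg")  # render off-screen, no display needed
import matplotlib.pyplot as plt


def ranked_barh(ax, counts, color, max_labeled=12, min_slots=5):
    """Hypothetical helper: horizontal bars ranked by value, largest on top."""
    # Position 0 is at the bottom, so an ascending sort puts the largest bar on top.
    items = sorted(counts.items(), key=lambda item: item[1])
    positions = list(range(len(items)))
    bars = ax.barh(positions, [value for _, value in items], height=0.6, color=color)
    ax.set_yticks(positions)
    ax.set_yticklabels([label for label, _ in items])
    # Reserve at least min_slots rows so a few bars do not fill the canvas.
    pad = max(0, min_slots - len(items)) / 2
    ax.set_ylim(-0.5 - pad, len(items) - 0.5 + pad)
    if len(items) <= max_labeled:
        ax.bar_label(bars, padding=3)  # print each value at the end of its bar
    return bars


# Illustrative data and colors; use c.accent and c.muted in a real chart.
counts = {"Payment gateway timeout": 30, "Expired session token": 10, "Rate limited": 20}
fig, ax = plt.subplots(figsize=(8, 4))
bars = ranked_barh(ax, counts, color="#4f8cff")
ax.axvline(25, color="#888888", linestyle="--", linewidth=1)  # hypothetical threshold
ax.text(25.3, -1.2, "alert threshold", color="#888888")
```

There is one series, so no legend: the title passed to `finish` would name it.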

## Gotchas the helpers exist for

- Retrieved labels and values: load them from a file. Never retype them into a shell command, where backticks or `$(...)` inside the text would be executed by the shell.
- Calendar gaps: a timeseries with missing days misleads on a continuous axis, because the line runs straight across the gap. `zero_fill_days` fills the missing days with zero. Skip it when zeros would be the lie (sparse sampling rather than absence of events).
- Rolling averages: `rolling_mean` is trailing, so early points average whatever exists so far. Do not center the window on data that ends today, since the latest points have no future values to average.
- Log scales: bars whose value equals the axis minimum get zero height. `log_floor` gives a lower bound one decade down.
- Negative values: matplotlib handles them, but check that the y limits include them and add a zero line when bars go both ways. Recharts y domains default to starting at zero, so pass an explicit `domain` on the `YAxis` when data is negative or log scaled.
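
The behaviors above can be sketched with the standard library alone. All function names and the CSV rows are hypothetical, and chartkit's own helpers may differ in detail. Prefer them in real scripts.

```python
import csv
import io
from datetime import date, timedelta


def load_pairs(f):
    """Hypothetical: read 'YYYY-MM-DD,count' rows from an open file, never via the shell."""
    return [(date.fromisoformat(day), int(count)) for day, count in csv.reader(f)]


def fill_missing_days(pairs):
    """Hypothetical: one entry per calendar day, zero where no row exists."""
    by_day = dict(pairs)
    start, end = min(by_day), max(by_day)
    days = (start + timedelta(days=i) for i in range((end - start).days + 1))
    return [(day, by_day.get(day, 0)) for day in days]


def trailing_mean(values, w):
    """Hypothetical: mean of up to w values ending at each point, with no lookahead."""
    windows = (values[max(0, i - w + 1):i + 1] for i in range(len(values)))
    return [sum(window) / len(window) for window in windows]


def domain_with_zero(values, pad=0.05):
    """Hypothetical: [low, high] covering the data and zero, with a small margin."""
    low, high = min(0, min(values)), max(0, max(values))
    margin = (high - low) * pad
    return [low - margin, high + margin]


# StringIO stands in for open("counts.csv"); 2024-03-03 is missing on purpose.
pairs = load_pairs(io.StringIO("2024-03-01,4\n2024-03-02,8\n2024-03-04,6\n"))
counts = [count for _, count in fill_missing_days(pairs)]
print(counts)                    # [4, 8, 0, 6]
print(trailing_mean(counts, 2))  # [4.0, 6.0, 4.0, 3.0]
```

The pair from `domain_with_zero` fits either `ax.set_ylim(*pair)` or the Recharts `domain` prop on a linear axis. A log axis cannot include zero, so it needs a positive floor instead.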

## Verification

Run a minimal render and look at it.

```bash
python3 -c "
import sys
sys.path.insert(0, '/path/to/graphing/scripts')
import chartkit as ck
import matplotlib.pyplot as plt
c = ck.theme()
fig, ax = plt.subplots(figsize=(8, 4))
ax.bar(['A', 'B', 'C'], [10, 30, 20], color=c.accent, width=0.5)
ck.finish(ax, title='chartkit smoke test')
print(ck.save(fig, '/tmp/ck_smoke'))
"
```

Confirm a non-empty PNG is written, then read it back and check it renders correctly.
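
The mechanical half of that check could be scripted as in this sketch, which reads the PNG signature and the dimensions from the IHDR chunk. The `png_size` helper is hypothetical, and the path assumes the smoke test wrote `/tmp/ck_smoke.png`.

```python
import os
import struct

PNG_SIGNATURE = b"\x89PNG\r\n\x1a\n"


def png_size(path):
    """Hypothetical helper: return (width, height) in pixels, or raise if not a PNG."""
    with open(path, "rb") as f:
        header = f.read(24)  # signature, chunk length, chunk type, width, height
    if len(header) < 24 or header[:8] != PNG_SIGNATURE or header[12:16] != b"IHDR":
        raise ValueError(f"{path} is empty or not a PNG")
    return struct.unpack(">II", header[16:24])  # two big-endian unsigned ints


smoke_path = "/tmp/ck_smoke.png"  # assumed output of the smoke test
if os.path.exists(smoke_path):
    print(png_size(smoke_path))
```

A valid header says nothing about overlapping labels or unreadable colors, so still look at the image.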
